---
name: Bug report
about: Create a report to help us improve
title: ""
labels: bug
assignees: ""
---

**Describe the bug**
A clear and concise description of the bug.

**To Reproduce**
Steps to reproduce the behavior:

1. Go to '...'
2. Click on '...'
3. Scroll down to '...'
4. See error

**Expected behavior**
A clear and concise description of what you expected to happen.

**Screenshots**
If applicable, add screenshots to help explain your problem.

**Workflow YAML file**
If it contains nothing sensitive, consider pasting your full Claude `workflow.yml` file.
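
A minimal sketch of what a shareable paste might look like, with secrets left as references and private values redacted. The workflow name, trigger, job name, runner, checkout step, `OWNER/ACTION@VERSION`, and both `EXAMPLE_*` variables are hypothetical placeholders, so replace the block with your own file.

```yaml
# Hypothetical example: replace with the contents of your own workflow file.
name: Claude # assumed workflow name
on:
  issue_comment: # assumed trigger
    types: [created]
jobs:
  claude: # assumed job name
    runs-on: ubuntu-latest # assumed runner
    steps:
      - uses: actions/checkout@v4 # assumed checkout step
      - uses: OWNER/ACTION@VERSION # placeholder: keep the exact action and version you use
        env:
          # Hypothetical variable: a secret reference shows only the name, not the value.
          EXAMPLE_API_KEY: ${{ secrets.EXAMPLE_API_KEY }}
          # Hypothetical variable: redact any private value written inline.
          EXAMPLE_ACCOUNT_ID: "<redacted>"
```

Redacting values while keeping keys, triggers, and version pins intact usually leaves enough detail to reproduce the setup.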

**API Provider**

- [ ] Anthropic First-Party API (default)
- [ ] AWS Bedrock
- [ ] GCP Vertex

**Additional context**
Add any other context about the problem here.
